# Anthropic courses

Welcome to Anthropic's educational courses. This repository currently contains five courses, which we suggest completing in the following order:

1. [Anthropic API fundamentals](./anthropic_api_fundamentals/README.md) - teaches the essentials of working with the Claude SDK, including getting an API key, setting model parameters, writing multimodal prompts, and streaming responses.
2. [Prompt engineering interactive tutorial](./prompt_engineering_interactive_tutorial/README.md) - a comprehensive step-by-step guide to key prompting techniques. [[AWS Workshop version](https://catalog.us-east-1.prod.workshops.aws/workshops/0644c9e9-5b82-45f2-8835-3b5aa30b1848/en-US)]
3. [Real world prompting](./real_world_prompting/README.md) - learn how to incorporate prompting techniques into complex, real-world prompts. [[Google Vertex version](https://github.com/anthropics/courses/tree/vertex/real_world_prompting)]
4. [Prompt evaluations](./prompt_evaluations/README.md) - learn how to write production prompt evaluations to measure the quality of your prompts.
5. [Tool use](./tool_use/README.md) - teaches how to implement tool use successfully in your workflows with Claude.

**Please note that these courses often use our lowest-cost model, Claude 3 Haiku, to keep API costs down for students following along. Feel free to use other Claude models if you prefer.**
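If you want to switch models while following along, one option is to keep the model name in a single place. Here is a minimal sketch, assuming the `anthropic` Python package and an `ANTHROPIC_API_KEY` environment variable. The `build_request` and `ask` helpers, the `COURSE_MODEL` variable, and the `max_tokens` value are hypothetical and not part of the course materials.

```python
import os

# Claude Haiku 4.5, the recommended replacement for the retired Claude 3 Haiku.
DEFAULT_MODEL = "claude-haiku-4-5-20251001"


def build_request(prompt, model=None):
    """Hypothetical helper: collect the arguments for one Messages API call."""
    # Precedence: explicit argument, then the hypothetical COURSE_MODEL
    # environment variable, then the low-cost default.
    chosen = model or os.environ.get("COURSE_MODEL") or DEFAULT_MODEL
    return {
        "model": chosen,
        "max_tokens": 256,  # Assumption: arbitrary small cap on output length.
        "messages": [{"role": "user", "content": prompt}],
    }


def ask(prompt, model=None):
    """Hypothetical helper: send one prompt and return the reply text."""
    # Imported here so build_request works without the SDK installed.
    import anthropic

    client = anthropic.Anthropic()  # Reads ANTHROPIC_API_KEY from the environment.
    response = client.messages.create(**build_request(prompt, model))
    # Read the response by block type, because the first block isn't always the answer.
    return "".join(block.text for block in response.content if block.type == "text")
```

With this setup, `ask("Hello, Claude")` uses the default model unless `COURSE_MODEL` is set, and passing `model=` overrides both for a single call.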